# Skills Cookbook - Claude Code Guide

## Project Overview

This Jupyter notebook cookbook demonstrates Claude's Skills feature for generating documents (Excel, PowerPoint, PDF). It's written for developers learning to integrate Skills into their applications.

## Quick Start Commands

### Environment Setup
```bash
# Create and activate virtual environment
python -m venv venv
source venv/bin/activate  # On Windows: venv\Scripts\activate

# Install dependencies (MUST use local whl for Skills support)
pip install -r requirements.txt

# Configure API key
cp .env.example .env
# Edit .env and add your ANTHROPIC_API_KEY
```

### Running Notebooks
```bash
# Launch Jupyter
jupyter notebook

# Or use VSCode with Jupyter extension
# Select the venv interpreter in VSCode: Cmd+Shift+P (Ctrl+Shift+P on Windows/Linux) → "Python: Select Interpreter"
```

### Testing & Verification
```bash
# Verify environment and SDK version
python -c "import anthropic; print(f'SDK Version: {anthropic.__version__}')"

# Check outputs directory for generated files
ls -lh outputs/
```

## Architecture Overview

### Directory Structure
```
skills/
├── notebooks/             # 3 progressive Jupyter notebooks
│   ├── 01_skills_introduction.ipynb
│   ├── 02_skills_financial_applications.ipynb  # WIP
│   └── 03_skills_custom_development.ipynb      # WIP
├── sample_data/           # Financial datasets for examples
├── custom_skills/         # Custom skill development area
├── outputs/               # Generated files (xlsx, pptx, pdf)
├── file_utils.py          # Files API helper functions
└── docs/                  # Implementation tracking
```

### Key Technical Details

**Beta API Requirements:**
- All Skills functionality uses `client.beta.*` namespace
- Required beta headers: `code-execution-2025-08-25`, `files-api-2025-04-14`, `skills-2025-10-02`
- Must use `client.beta.messages.create()` with `container` parameter
- Code execution tool (`code_execution_20250825`) is REQUIRED
- Use pre-built Agent skills by referencing their `skill_id` or create and upload your own via the Skills API
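
A minimal sketch of how these requirements might combine into one request. The beta names and tool type come from this guide; the `build_skill_request` helper, the model placeholder, the `max_tokens` default, the tool `name`, and the shape of the `container` entry are assumptions to check against the API reference.

```python
# Beta flags listed in this guide, passed per request.
BETAS = ["code-execution-2025-08-25", "files-api-2025-04-14", "skills-2025-10-02"]


def build_skill_request(model: str, skill_id: str, prompt: str, max_tokens: int = 4096) -> dict:
    """Hypothetical helper: build kwargs for client.beta.messages.create()."""
    return {
        "model": model,
        "max_tokens": max_tokens,  # Assumed default; tune per example
        "betas": list(BETAS),  # Copy so callers cannot mutate the shared list
        # Assumed container shape for a pre-built skill
        "container": {
            "skills": [{"type": "anthropic", "skill_id": skill_id, "version": "latest"}]
        },
        # Required tool; the "name" value is an assumption
        "tools": [{"type": "code_execution_20250825", "name": "code_execution"}],
        "messages": [{"role": "user", "content": prompt}],
    }


# "your-model-id" is a placeholder, not a real model name
request = build_skill_request("your-model-id", "xlsx", "Create a monthly budget workbook")
# response = client.beta.messages.create(**request)
```

Building the arguments in one place makes it harder for a notebook cell to drop the tool or one of the beta flags.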

**Files API Integration:**
- Skills generate files, and the response references each one by its `file_id`
- Use `client.files.download()` to download files (GA in SDK 2.x; `client.beta.files` still works)
- Use `client.files.retrieve_metadata()` to get file info
- Helper functions in `file_utils.py` handle extraction and download
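
A minimal sketch of the two Files API calls working together, assuming `client` is an initialized SDK 2.x client. The `save_file` function is hypothetical and is not the code in `file_utils.py`.

```python
from pathlib import Path


def save_file(client, file_id: str, out_dir: str = "outputs") -> Path:
    """Hypothetical helper: download one generated file into out_dir."""
    metadata = client.files.retrieve_metadata(file_id)
    target_dir = Path(out_dir)
    target_dir.mkdir(parents=True, exist_ok=True)
    # Keep only the base name so the file cannot land outside out_dir
    path = target_dir / Path(metadata.filename).name
    # download() returns a binary response object; read() yields its bytes
    path.write_bytes(client.files.download(file_id).read())
    return path
```

Fetching the metadata first lets the saved file keep the name the skill gave it.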

**Built-in Skills:**
- `xlsx` - Excel workbooks with formulas and charts
- `pptx` - PowerPoint presentations
- `pdf` - PDF documents
- `docx` - Word documents

## Development Gotchas

### 1. SDK Version
**Important**: Ensure you have the Anthropic SDK version 2.0.0 or later. In 2.x the Skills and Files APIs are GA (`client.skills`, `client.files`); skill objects expose `display_name` / `latest_version_id` and skill versions are addressed by `id`.
```bash
pip install "anthropic>=2.0.0"
# Restart Jupyter kernel after installation if upgrading!
```
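
A setup cell can fail fast on an old SDK. This is a minimal sketch with a hypothetical `meets_minimum` helper; it assumes a `major.minor[.patch]` version string and ignores pre-release suffixes.

```python
import re


def meets_minimum(version: str, minimum: tuple = (2, 0, 0)) -> bool:
    """Hypothetical helper: compare the numeric release part of a version string."""
    match = re.match(r"(\d+)\.(\d+)(?:\.(\d+))?", version)
    if match is None:
        raise ValueError(f"Unrecognized version: {version!r}")
    # Compare integers: as plain strings, "10.0.0" sorts before "2.0.0"
    release = tuple(int(part or 0) for part in match.groups())
    return release >= minimum


print(meets_minimum("1.9.3"))   # False
print(meets_minimum("10.0.0"))  # True
```

In a notebook, pass `anthropic.__version__`. That value reflects the module the kernel has already loaded, so it also shows whether a restart is still needed after an upgrade.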

### 2. Beta Namespace for Skills Messages
**Problem**: `client.messages.create()` does not recognize the `betas` parameter
**Solution**: Use `client.beta.messages.create()` for requests that pass `betas=[...]`; download files with `client.files.download()`
```python
# ❌ Wrong
response = client.messages.create(container={...}, betas=[...])
content = client.files.content(file_id)

# ✅ Correct
response = client.beta.messages.create(container={...}, betas=[...])
content = client.files.download(file_id)
```

### 3. Beta Headers Placement
**Problem**: Setting Skills beta in default_headers requires code_execution on ALL requests
**Solution**: Use `betas` parameter per-request instead
```python
from anthropic import Anthropic

# ❌ Wrong (affects all requests)
client = Anthropic(default_headers={"anthropic-beta": "skills-2025-10-02"})

# ✅ Correct (per-request)
client = Anthropic()
response = client.beta.messages.create(
    betas=["code-execution-2025-08-25", "files-api-2025-04-14", "skills-2025-10-02"],
    # ...
)
```

### 4. File ID Extraction
**Problem**: The response structure differs from a standard Messages API response
**Solution**: Read file IDs from `bash_code_execution_tool_result.content.content[0].file_id`
```python
# Use file_utils.extract_file_ids() - handles beta response structure
from file_utils import extract_file_ids, download_all_files
file_ids = extract_file_ids(response)
```
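
To show the nesting, here is a minimal sketch of that traversal. It assumes `bash_code_execution_tool_result` is the `type` of a block in `response.content`; `collect_file_ids` and the stand-in response are hypothetical, and `extract_file_ids()` may handle more cases.

```python
from types import SimpleNamespace as NS


def collect_file_ids(response) -> list:
    """Hypothetical helper: return unique file IDs in the order they appear."""
    file_ids = []
    for block in response.content:
        # Assumption: tool results are identified by this block type
        if getattr(block, "type", None) != "bash_code_execution_tool_result":
            continue
        result = getattr(block, "content", None)
        # Walk every output item, not just [0], in case a call produced several files
        for item in getattr(result, "content", None) or []:
            file_id = getattr(item, "file_id", None)
            if file_id and file_id not in file_ids:
                file_ids.append(file_id)
    return file_ids


# Stand-in response that mirrors the path above
fake_response = NS(content=[
    NS(type="text", text="Done."),
    NS(type="bash_code_execution_tool_result", content=NS(content=[NS(file_id="file_demo")])),
])
print(collect_file_ids(fake_response))  # ['file_demo']
```

The `getattr` defaults let the loop skip tool results that produced no files instead of raising.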

### 5. Files API Response Objects
**Problem**: `'BinaryAPIResponse' object has no attribute 'content'`, `'FileMetadata' object has no attribute 'size'`
**Solution**: Use `.read()` for file content and `.size_bytes` for file size
```python
# ❌ Wrong
file_content = client.files.download(file_id)
with open(path, 'wb') as f:
    f.write(file_content.content)  # No .content attribute!

# ✅ Correct
file_content = client.files.download(file_id)
with open(path, 'wb') as f:
    f.write(file_content.read())  # Use .read()

# FileMetadata fields: id, filename, size_bytes (not size), mime_type, created_at, type, downloadable, expires_at
metadata = client.files.retrieve_metadata(file_id)
print(f"Size: {metadata.size_bytes} bytes")  # Use size_bytes, not size
```

### 6. Jupyter Kernel Selection
**Problem**: A kernel running the wrong Python interpreter loads the wrong dependencies
**Solution**: Always select the venv kernel in VSCode/Jupyter
- VSCode: Cmd+Shift+P → "Python: Select Interpreter" → select venv
- Jupyter: Kernel → Change Kernel → select venv
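
A quick cell can confirm the selection worked. This sketch assumes the environment was created with `python -m venv`, where `sys.prefix` differs from `sys.base_prefix`; the `in_virtualenv` name is hypothetical.

```python
import sys


def in_virtualenv(prefix: str = sys.prefix, base_prefix: str = sys.base_prefix) -> bool:
    """Hypothetical helper: a venv points sys.prefix at itself, not the base install."""
    return prefix != base_prefix


print(f"Interpreter: {sys.executable}")
if not in_virtualenv():
    print("Warning: this kernel is not running inside a venv")
```

The check only proves that some venv is active, so also confirm the printed path points into this project's `venv/`.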

### 7. Module Reload Required
**Problem**: Changes to `file_utils.py` are not reflected in running notebooks
**Solution**: Restart the kernel or reload the module
```python
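import importlib
import file_utils  # reload() needs the module object itself
importlib.reload(file_utils)
from file_utils import extract_file_ids, download_all_files  # Rebind names imported earlier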
```
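
`importlib.reload()` updates the module object, but names copied out earlier with `from ... import` still point at the old functions. A small sketch of that behavior, using a throwaway `demo_utils` module (hypothetical) in place of `file_utils`:

```python
import importlib
import sys
import tempfile
from pathlib import Path

with tempfile.TemporaryDirectory() as tmp:
    source = Path(tmp) / "demo_utils.py"  # Hypothetical stand-in module
    source.write_text("def label():\n    return 'old'\n")
    sys.path.insert(0, tmp)
    importlib.invalidate_caches()  # Let the import system see the new file

    import demo_utils
    from demo_utils import label

    # Simulate editing the file while the kernel is running
    source.write_text("def label():\n    return 'edited'\n")
    importlib.reload(demo_utils)

    via_module = demo_utils.label()  # Looked up on the reloaded module
    via_name = label()               # Still bound to the original function
    sys.path.remove(tmp)

print(via_module, via_name)  # edited old
```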

### 8. Document Generation Times
**Problem**: File creation takes longer than a typical API call, so users may think the cell is frozen
**Actual Observed Times:**
- Excel: ~2 minutes
- PowerPoint: ~1-2 minutes (simple 2-3 slide presentations)
- PDF: ~1-2 minutes

**Solution**: Add clear timing expectations before file creation cells
```markdown
**⏱️ Note**: Excel generation typically takes 1-2 minutes.
Be patient - the cell will show [*] while running!
```
**Important**: Keep examples simple and focused; well-scoped examples consistently finish in about 1-2 minutes.
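
The same expectation can also be printed from the cell itself. A minimal sketch with a hypothetical `timed` context manager; the message wording is an assumption.

```python
import time
from contextlib import contextmanager


@contextmanager
def timed(label: str, expected: str = "1-2 minutes"):
    """Hypothetical helper: announce the expected wait, then report elapsed time."""
    print(f"{label} started; this usually takes {expected}...", flush=True)
    start = time.monotonic()  # Unaffected by system clock changes
    try:
        yield
    finally:
        # Runs even if the wrapped call raises
        print(f"{label} ended after {time.monotonic() - start:.1f}s")


with timed("Excel generation", expected="about 2 minutes"):
    time.sleep(0.01)  # Stand-in for the client.beta.messages.create() call
```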

## Common Tasks

### Adding a New Notebook Section
1. Follow existing structure in `01_skills_introduction.ipynb`
2. Include setup cell with imports and beta headers
3. Show API call, response handling, file download
4. Add error handling examples
5. Update `docs/skills_cookbook_plan.md` checklist

### Creating Sample Data
1. Add realistic financial data to `sample_data/`
2. Use CSV for tabular data and JSON for nested or structured data
3. Include a header row and consistent formatting
4. Load the file in the notebook with pandas
5. Keep each file under 100KB
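
The format and size rules can be checked before committing. A minimal sketch, assuming 100KB means 100 × 1024 bytes and files are UTF-8; `check_sample` is hypothetical.

```python
import csv
import json
from pathlib import Path

MAX_BYTES = 100 * 1024  # Assumption: 100KB measured in units of 1024 bytes


def check_sample(path: Path) -> list:
    """Hypothetical helper: return a list of problems (empty if none found)."""
    problems = []
    if path.stat().st_size >= MAX_BYTES:
        problems.append("file is 100KB or larger")
    suffix = path.suffix.lower()
    if suffix == ".csv":
        with path.open(newline="", encoding="utf-8") as f:
            rows = [row for row in csv.reader(f) if row]  # Skip blank lines
        if len(rows) < 2:
            problems.append("needs a header row and at least one data row")
        elif any(len(row) != len(rows[0]) for row in rows[1:]):
            problems.append("row width differs from the header")
    elif suffix == ".json":
        try:
            json.loads(path.read_text(encoding="utf-8"))
        except json.JSONDecodeError:
            problems.append("invalid JSON")
    else:
        problems.append("use .csv or .json")
    return problems
```

It treats the first CSV row as the header without verifying that it is one, so still look at the file.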

### Testing File Download
1. Run the notebook cell that generates the file
2. Check the response for a `file_id`
3. Download with the `download_all_files()` helper
4. Verify the file exists in the `outputs/` directory
5. Open the file in its native app to validate it

**Note**: Files are overwritten by default. You'll see `[overwritten]` in the download summary when a file already existed. Set `overwrite=False` to prevent this.
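
A minimal sketch of that overwrite rule. The `write_output` helper and its status strings are hypothetical; with `overwrite=False`, an existing file is not overwritten.

```python
from pathlib import Path


def write_output(path: Path, data: bytes, overwrite: bool = True) -> str:
    """Hypothetical helper: write data and report what happened."""
    existed = path.exists()  # Check before writing so the status is accurate
    if existed and not overwrite:
        return "skipped"  # Do not overwrite the existing file
    path.parent.mkdir(parents=True, exist_ok=True)
    path.write_bytes(data)
    return "overwritten" if existed else "created"
```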

### Debugging API Errors
1. Check SDK version: `anthropic.__version__` should be `2.0.0` or later
2. Verify beta headers are passed per-request
3. Ensure code_execution tool is included
4. Check response structure with `print(response)`
5. Look for error details in `response.stop_reason`
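
The beta and tool checks can be run on the request arguments before calling the API. A minimal sketch, assuming the arguments are held in a dict; `diagnose` is a hypothetical helper.

```python
REQUIRED_BETAS = {"code-execution-2025-08-25", "files-api-2025-04-14", "skills-2025-10-02"}


def diagnose(request: dict) -> list:
    """Hypothetical helper: list likely misconfigurations in Skills request kwargs."""
    problems = []
    missing = REQUIRED_BETAS - set(request.get("betas", []))
    if missing:
        # Sort so the message is stable between runs
        problems.append(f"missing betas: {', '.join(sorted(missing))}")
    tool_types = {tool.get("type") for tool in request.get("tools", [])}
    if "code_execution_20250825" not in tool_types:
        problems.append("missing code execution tool")
    if "container" not in request:
        problems.append("missing container parameter")
    return problems


print(diagnose({"betas": sorted(REQUIRED_BETAS), "container": {}}))
# ['missing code execution tool']
```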

## Testing Checklist

Before committing notebook changes:
- [ ] Restart kernel and run all cells
- [ ] Verify all file downloads work
- [ ] Check `outputs/` for generated files
- [ ] Validate files open correctly in native apps
- [ ] Update `docs/skills_cookbook_plan.md` checklist
- [ ] Test in fresh virtual environment
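
A rough signature check can catch empty or corrupt downloads before you open each file by hand. This sketch relies on PDFs starting with `%PDF-` and on xlsx, pptx, and docx files being ZIP archives that contain `[Content_Types].xml`; `looks_valid` is hypothetical and does not replace opening the files.

```python
import zipfile
from pathlib import Path


def looks_valid(path: Path) -> bool:
    """Hypothetical helper: cheap format check based on the file extension."""
    suffix = path.suffix.lower()
    if suffix == ".pdf":
        with path.open("rb") as f:
            return f.read(5) == b"%PDF-"
    if suffix in {".xlsx", ".pptx", ".docx"}:
        if not zipfile.is_zipfile(path):
            return False
        with zipfile.ZipFile(path) as archive:
            return "[Content_Types].xml" in archive.namelist()
    return path.stat().st_size > 0  # Other types: only require non-empty


outputs = Path("outputs")
if outputs.is_dir():
    for item in sorted(p for p in outputs.iterdir() if p.is_file()):
        print(item.name, "ok" if looks_valid(item) else "CHECK")
```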

## Resources

- **API Reference**: https://docs.claude.com/en/api/messages
- **Files API**: https://docs.claude.com/en/api/files-content
- **Skills Documentation**: https://docs.claude.com/en/docs/agents-and-tools/agent-skills/overview

## Project-Specific Notes

- **Focus Domain**: Finance & Analytics with practical business applications
- **Target Audience**: Intermediate developers and business analysts
- **Notebook 1**: Complete and tested (file downloads working)
- **Notebook 2**: Financial Applications - next priority
- **Notebook 3**: Custom Skills Development - after Notebook 2

## Environment Variables

Required in `.env`:
```bash
ANTHROPIC_API_KEY=your-api-key-here
```

Optional (for advanced examples):
```bash
ANTHROPIC_BASE_URL=https://api.anthropic.com  # If using proxy
```
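
A minimal sketch for validating these variables early, assuming `.env` has already been loaded into the process environment (for example with python-dotenv's `load_dotenv()`). The `read_settings` helper is hypothetical.

```python
import os


def read_settings(env=os.environ) -> dict:
    """Hypothetical helper: return keyword arguments for the Anthropic client."""
    api_key = env.get("ANTHROPIC_API_KEY", "").strip()
    # Reject both a missing key and the unedited placeholder
    if not api_key or api_key == "your-api-key-here":
        raise RuntimeError("Set ANTHROPIC_API_KEY in .env")
    settings = {"api_key": api_key}
    base_url = env.get("ANTHROPIC_BASE_URL", "").strip()
    if base_url:  # Optional: only set when routing through a proxy
        settings["base_url"] = base_url
    return settings


# client = Anthropic(**read_settings())
```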
