# Claude Skills Cookbook 🚀

A guide to using Claude's Skills feature for document generation, data analysis, and business automation. This cookbook shows how to use Claude's built-in skills to create Excel, PowerPoint, and PDF files, and how to build custom skills for specialized workflows.

> **🎯 See Skills in Action:** Check out **[Claude Creates Files](https://www.anthropic.com/news/create-files)** to see how these Skills power Claude's ability to create and edit documents directly in Claude.ai and the desktop app!

## What are Skills?

Skills are organized packages of instructions, executable code, and resources that give Claude specialized capabilities for specific tasks. Think of them as "expertise packages" that Claude can discover and load dynamically to:

- Create professional documents (Excel, PowerPoint, PDF, Word)
- Perform complex data analysis and visualization
- Apply company-specific workflows and branding
- Automate business processes with domain expertise

📖 Read our engineering blog post: [Equipping agents for the real world with Agent Skills](https://www.anthropic.com/engineering/equipping-agents-for-the-real-world-with-agent-skills)

## Key Features

- ✨ **Progressive Disclosure Architecture** - A skill's full instructions load only when a task needs them, which reduces token usage
- 📊 **Financial Focus** - Real-world examples for finance and business analytics
- 🔧 **Custom Skills Development** - Learn to build and deploy your own skills
- 🎯 **Production-Ready Examples** - Code you can adapt for immediate use
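To make progressive disclosure concrete, here is a toy model of the idea: every skill's short description is always visible, while its full instructions are added only when the task calls for that skill. This is a minimal sketch, not how Claude implements it. The `Skill` class, `build_context`, and the sample text are all hypothetical.

```python
from dataclasses import dataclass


@dataclass
class Skill:
    """Hypothetical model of a skill (not an SDK class)."""

    name: str
    description: str   # Short metadata, always in context
    instructions: str  # Long body, added only on demand


def build_context(skills, needed):
    """Return all skill metadata plus full instructions for the needed skills."""
    parts = [f"{s.name}: {s.description}" for s in skills]
    parts += [s.instructions for s in skills if s.name in needed]
    return "\n".join(parts)


# Illustrative text only, not the real skill contents
skills = [
    Skill("xlsx", "Create Excel workbooks", "Long spreadsheet instructions"),
    Skill("pdf", "Create PDF documents", "Long PDF instructions"),
]

context = build_context(skills, needed={"xlsx"})
print(context)
```

With this design, an unused skill costs only its one line of metadata.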

## Cookbook Structure

### 📚 [Notebook 1: Introduction to Skills](notebooks/01_skills_introduction.ipynb)

Learn the fundamentals of Claude's Skills feature with quick-start examples.

- Understanding Skills architecture
- Setting up the API with beta headers
- Creating your first Excel spreadsheet
- Generating PowerPoint presentations
- Exporting to PDF format

### 💼 [Notebook 2: Financial Applications](notebooks/02_skills_financial_applications.ipynb)

Explore business use cases with realistic sample financial data.

- Building financial dashboards with charts and pivot tables
- Portfolio analysis and investment reporting
- Cross-format workflows: CSV → Excel → PowerPoint → PDF
- Token optimization strategies

### 🔧 [Notebook 3: Custom Skills Development](notebooks/03_skills_custom_development.ipynb)

Learn to design and build your own specialized skills.

- Building a financial ratio calculator
- Creating a company brand guidelines skill
- Advanced: Financial modeling suite
- [Best practices](https://docs.claude.com/en/docs/agents-and-tools/agent-skills/best-practices) and security considerations

## Quick Start

### Prerequisites

- Python 3.8 or higher
- Anthropic API key ([get one here](https://console.anthropic.com/))
- Jupyter Notebook or JupyterLab

### Installation

1. **Clone the repository**

```bash
git clone https://github.com/anthropics/claude-cookbooks.git
cd claude-cookbooks/skills
```

2. **Create a virtual environment** (recommended)

```bash
python -m venv venv
source venv/bin/activate  # On Windows: venv\Scripts\activate
```

3. **Install dependencies**

```bash
pip install -r requirements.txt
```

4. **Configure your API key**

```bash
cp .env.example .env
# Edit .env and add your ANTHROPIC_API_KEY
```

5. **Launch Jupyter**

```bash
jupyter notebook
```

6. **Start with Notebook 1**

   Open `notebooks/01_skills_introduction.ipynb` and follow along!

## Sample Data

The cookbook includes realistic financial datasets in `sample_data/`:

- 📊 **financial_statements.csv** - Quarterly P&L, balance sheet, and cash flow data
- 💰 **portfolio_holdings.json** - Investment portfolio with performance metrics
- 📋 **budget_template.csv** - Department budget with variance analysis
- 📈 **quarterly_metrics.json** - KPIs and operational metrics
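Before handing a dataset to a skill, it can help to check its shape. This minimal sketch assumes you run it from the `skills/` directory, that each CSV starts with a header row, and that each JSON file holds an object or a list. The `summarize` helper is hypothetical and is not part of the cookbook.

```python
import csv
import json
from pathlib import Path


def summarize(path):
    """Hypothetical helper: describe the shape of a CSV or JSON file."""
    path = Path(path)
    with path.open(newline="", encoding="utf-8") as f:
        if path.suffix == ".csv":
            rows = list(csv.reader(f))
            # Assumption: the first row is the header
            return {"columns": rows[0] if rows else [], "rows": max(len(rows) - 1, 0)}
        data = json.load(f)
    # Assumption: the top-level JSON value is an object or a list
    if isinstance(data, dict):
        return {"keys": list(data)}
    return {"items": len(data)}


data_dir = Path("sample_data")
if data_dir.is_dir():
    for item in sorted(data_dir.iterdir()):
        if item.suffix in {".csv", ".json"}:
            print(item.name, summarize(item))
```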

## Project Structure

```
skills/
├── notebooks/                    # Jupyter notebooks
│   ├── 01_skills_introduction.ipynb
│   ├── 02_skills_financial_applications.ipynb
│   └── 03_skills_custom_development.ipynb
├── sample_data/                  # Financial datasets
│   ├── financial_statements.csv
│   ├── portfolio_holdings.json
│   ├── budget_template.csv
│   └── quarterly_metrics.json
├── custom_skills/                # Your custom skills
│   ├── financial_analyzer/
│   ├── brand_guidelines/
│   └── report_generator/
├── outputs/                      # Generated files
├── docs/                         # Documentation
├── requirements.txt              # Python dependencies
├── .env.example                  # Environment template
└── README.md                     # This file
```

## API Configuration

Skills require specific beta headers. The notebooks handle this automatically, but here's what's happening behind the scenes:

```python
from anthropic import Anthropic

client = Anthropic(
    api_key="your-api-key",
    default_headers={
        "anthropic-beta": "code-execution-2025-08-25,files-api-2025-04-14,skills-2025-10-02"
    }
)
```

**Required Beta Headers:**

- `code-execution-2025-08-25` - Enables code execution for Skills
- `files-api-2025-04-14` - Required for downloading generated files
- `skills-2025-10-02` - Enables Skills feature

## Working with Generated Files

When Skills create documents (Excel, PowerPoint, PDF, etc.), the response contains a `file_id` for each file rather than the file content itself. Use the **Files API** to download the content.

### How It Works

1. **Skills create files** during code execution
2. **The response includes a `file_id`** for each created file
3. **Use the Files API** to download the file content
4. **Save the file locally** or process it as needed

### Example: Creating and Downloading an Excel File

```python
from anthropic import Anthropic

client = Anthropic(api_key="your-api-key")

# Step 1: Use a skill to create a file
response = client.messages.create(
    model="claude-sonnet-5-5",
    max_tokens=4096,
    container={
        "skills": [
            {"type": "anthropic", "skill_id": "xlsx", "version": "latest"}
        ]
    },
    tools=[{"type": "code_execution_20250825", "name": "code_execution"}],
    messages=[{
        "role": "user",
        "content": "Create an Excel file with a simple budget spreadsheet"
    }]
)

# Step 2: Extract file_id from the response
file_id = None
for block in response.content:
    if block.type == "tool_result" and hasattr(block, 'output'):
        # Look for file_id in the tool output
        if 'file_id' in str(block.output):
            file_id = extract_file_id(block.output)  # Parse the file_id
            break

# Step 3: Download the file using Files API
if file_id:
    file_content = client.files.download(file_id=file_id)

    # Step 4: Save to disk
    with open("outputs/budget.xlsx", "wb") as f:
        f.write(file_content.read())

    print(f"✅ File downloaded: budget.xlsx")
```
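The example above keeps a single `file_id`, but one request can produce several files. One way to collect them all without depending on the exact response layout is to walk the response as plain data. This is a minimal sketch: `find_file_ids` is a hypothetical helper, and the sample payload is made up for illustration.

```python
def find_file_ids(node):
    """Hypothetical helper: collect unique file_id values in order of appearance."""
    found = []
    if isinstance(node, dict):
        if isinstance(node.get("file_id"), str):
            found.append(node["file_id"])
        for value in node.values():
            found.extend(find_file_ids(value))
    elif isinstance(node, list):
        for item in node:
            found.extend(find_file_ids(item))
    # dict.fromkeys drops duplicates while preserving order
    return list(dict.fromkeys(found))


# Made-up payload, not real API output
payload = {
    "content": [
        {"type": "text", "text": "Done."},
        {"content": {"content": [{"file_id": "file_a"}, {"file_id": "file_b"}]}},
        {"content": {"content": [{"file_id": "file_a"}]}},
    ]
}

print(find_file_ids(payload))  # ['file_a', 'file_b']
```

Assuming the SDK response is a Pydantic model, you would call `find_file_ids(response.model_dump())` and download each ID in turn.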

### Files API Methods

The Files API is GA in the Anthropic SDK 2.x, so these calls live on `client.files` (the older `client.beta.files` namespace still works).

```python
from anthropic import Anthropic

client = Anthropic(api_key="your-api-key")

# Download file content (binary)
content = client.files.download(file_id="file_abc123...")
with open("output.xlsx", "wb") as f:
    f.write(content.read())  # Use .read() not .content

# Get file metadata
info = client.files.retrieve_metadata(file_id="file_abc123...")
print(f"Filename: {info.filename}, Size: {info.size_bytes} bytes")  # Use size_bytes not size

# List files (.data holds the first page of results)
files = client.files.list()
for file in files.data:
    print(f"{file.filename} - {file.created_at}")

# Delete a file
client.files.delete(file_id="file_abc123...")
```

**Important Notes:**

- Files are stored temporarily on Anthropic's servers
- Downloaded files should be saved to your local `outputs/` directory
- The Files API uses the same API key as the Messages API
- All notebooks include helper functions for file download
- **Files are overwritten by default** - rerunning cells will replace existing files (you'll see `[overwritten]` in the output)
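The save-and-overwrite behavior described above can be sketched as follows. `save_output` is a hypothetical stand-in, and the notebooks' own helper functions may differ in name and signature.

```python
from pathlib import Path


def save_output(data, filename, out_dir="outputs"):
    """Hypothetical helper: write bytes to out_dir; return True if a file was replaced."""
    # Keep only the final path component so the file stays inside out_dir
    target = Path(out_dir) / Path(filename).name
    target.parent.mkdir(parents=True, exist_ok=True)
    existed = target.exists()
    target.write_bytes(data)
    print(f"Saved {target}" + (" [overwritten]" if existed else ""))
    return existed
```

For example, `save_output(content.read(), info.filename)` saves a download under the filename reported by its metadata.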

See the [Files API documentation](https://docs.claude.com/en/api/files-content) for complete details.

## Built-in Skills Reference

Claude comes with these pre-built skills:

| Skill      | ID     | Description                                                                 |
| ---------- | ------ | --------------------------------------------------------------------------- |
| Excel      | `xlsx` | Create and manipulate Excel workbooks with formulas, charts, and formatting |
| PowerPoint | `pptx` | Generate professional presentations with slides, charts, and transitions    |
| PDF        | `pdf`  | Create formatted PDF documents with text, tables, and images                |
| Word       | `docx` | Generate Word documents with rich formatting and structure                  |
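The IDs in the table are the `skill_id` values you pass in the `container` argument. Here is a minimal sketch that builds that argument and catches typos early, assuming the same entry format as the Excel example. `skills_container` is a hypothetical helper, not an SDK function.

```python
# IDs from the table above
BUILTIN_SKILL_IDS = {"xlsx", "pptx", "pdf", "docx"}


def skills_container(*skill_ids, version="latest"):
    """Hypothetical helper: build a container argument for built-in skills."""
    unknown = sorted(set(skill_ids) - BUILTIN_SKILL_IDS)
    if unknown:
        raise ValueError(f"Unknown built-in skill IDs: {unknown}")
    return {
        "skills": [
            {"type": "anthropic", "skill_id": skill_id, "version": version}
            for skill_id in skill_ids
        ]
    }


# Enable both Excel and PowerPoint for one request
container = skills_container("xlsx", "pptx")
print(container)
```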

## Creating Custom Skills

Custom skills follow this structure:

```
my_skill/
├── SKILL.md           # Required: Instructions for Claude
├── scripts/           # Optional: Python/JS code
│   └── processor.py
└── resources/         # Optional: Templates, data
    └── template.xlsx
```
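This layout can be scaffolded with a few lines of Python. The sketch assumes `SKILL.md` opens with YAML frontmatter holding `name` and `description` fields; check the Skills documentation for the current naming rules. `scaffold_skill` is a hypothetical helper.

```python
import json
from pathlib import Path


def scaffold_skill(root, name, description):
    """Hypothetical helper: create the skill layout without clobbering SKILL.md."""
    skill_dir = Path(root) / name
    for subdir in ("scripts", "resources"):
        (skill_dir / subdir).mkdir(parents=True, exist_ok=True)

    skill_md = skill_dir / "SKILL.md"
    if not skill_md.exists():
        # Assumed frontmatter fields: name and description.
        # json.dumps quotes the description so characters like ":" stay valid YAML.
        skill_md.write_text(
            "---\n"
            f"name: {name}\n"
            f"description: {json.dumps(description, ensure_ascii=False)}\n"
            "---\n\n"
            f"# {name}\n\n"
            "Instructions for Claude go here.\n",
            encoding="utf-8",
        )
    return skill_dir
```

For example, `scaffold_skill("custom_skills", "my-skill", "Summarizes budget variance.")` creates the directories and a starter `SKILL.md` (the name and description here are placeholders).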

Learn more in [Notebook 3](notebooks/03_skills_custom_development.ipynb).

## Common Use Cases

### Financial Reporting

- Automated quarterly reports
- Budget variance analysis
- Investment performance dashboards

### Data Analysis

- Excel-based analytics with complex formulas
- Pivot table generation
- Statistical analysis and visualization

### Document Automation

- Branded presentation generation
- Report compilation from multiple sources
- Cross-format document conversion

## Performance Tips

1. **Use Progressive Disclosure**: Skills load in stages, so keep `SKILL.md` concise and move detail into separate files to minimize token usage
2. **Batch Operations**: Process multiple files in a single conversation
3. **Compose Skills**: Combine multiple skills in one request for complex workflows
4. **Reuse Containers**: Pass a previous container ID to reuse its loaded skills
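Tips 2 to 4 work together: enable several skills up front, then keep sending follow-up turns to the same container. This minimal sketch only builds the request arguments. It assumes a container is reused by setting an `id` key in `container`; `follow_up` and the sample values are hypothetical.

```python
import copy


def follow_up(request, container_id, assistant_content, user_text):
    """Hypothetical helper: extend a request with a new turn in the same container."""
    next_request = copy.deepcopy(request)  # Leave the original request untouched
    next_request["container"]["id"] = container_id  # Assumed reuse mechanism
    next_request["messages"] += [
        {"role": "assistant", "content": assistant_content},
        {"role": "user", "content": user_text},
    ]
    return next_request


# Two skills composed in one request (model, max_tokens, and tools omitted)
first = {
    "container": {
        "skills": [
            {"type": "anthropic", "skill_id": "xlsx", "version": "latest"},
            {"type": "anthropic", "skill_id": "pptx", "version": "latest"},
        ]
    },
    "messages": [{"role": "user", "content": "Build a budget workbook"}],
}

# Placeholder ID and reply standing in for values from the first response
second = follow_up(first, "container_123", "Workbook created.", "Now turn it into slides")
```

In real use, the ID and reply would come from the previous response, assumed here to be `response.container.id` and `response.content`.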

## Troubleshooting

### Common Issues

**API Key Not Found**

```
ValueError: ANTHROPIC_API_KEY not found
```

→ Make sure you've copied `.env.example` to `.env` and added your key
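To see where the key is (or is not) set without printing it, you can run a quick check like this one. It is a minimal sketch that assumes simple `NAME=value` lines in `.env`; `locate_api_key` is a hypothetical helper.

```python
import os
from pathlib import Path


def locate_api_key(env_file=".env"):
    """Hypothetical helper: return where the key is set, or None if it is missing."""
    if os.environ.get("ANTHROPIC_API_KEY"):
        return "environment"
    path = Path(env_file)
    if path.is_file():
        for line in path.read_text(encoding="utf-8").splitlines():
            # Assumption: plain NAME=value lines, optionally quoted
            name, _, value = line.partition("=")
            if name.strip() == "ANTHROPIC_API_KEY" and value.strip().strip("\"'"):
                return str(path)
    return None


print(locate_api_key() or "ANTHROPIC_API_KEY not found")
```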

**Skills Beta Header Missing**

```
Error: Skills feature requires beta header
```

→ Ensure your client sends the beta headers listed under [API Configuration](#api-configuration)
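The `anthropic-beta` header is one comma-separated string, so a missing entry is easy to overlook. Here is a minimal sketch that compares a header value against the three values this README requires; `missing_betas` is a hypothetical helper.

```python
# Values from the API Configuration section
REQUIRED_BETAS = (
    "code-execution-2025-08-25",
    "files-api-2025-04-14",
    "skills-2025-10-02",
)


def missing_betas(header_value):
    """Hypothetical helper: list required betas absent from the header value."""
    present = {part.strip() for part in header_value.split(",")}
    return [beta for beta in REQUIRED_BETAS if beta not in present]


print(missing_betas("code-execution-2025-08-25,files-api-2025-04-14"))
# ['skills-2025-10-02']
```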

**Token Limit Exceeded**

```
Error: Request exceeds token limit
```

→ Split large operations across smaller requests, or rely on progressive disclosure so that only the needed instructions are loaded
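For tabular input, one way to split the work is to send the data in pieces that each repeat the header row. This minimal sketch uses character count as a rough stand-in for tokens and assumes no field contains a line break; `chunk_csv` is a hypothetical helper.

```python
def chunk_csv(text, max_chars):
    """Hypothetical helper: split CSV text into chunks that each keep the header."""
    header, *rows = text.splitlines()  # Assumption: one record per line
    chunks, current, size = [], [header], len(header)
    for row in rows:
        # Start a new chunk if this row would exceed the budget. Every chunk
        # keeps at least one row, so a single oversized row can still exceed it.
        if len(current) > 1 and size + len(row) + 1 > max_chars:
            chunks.append("\n".join(current))
            current, size = [header], len(header)
        current.append(row)
        size += len(row) + 1  # +1 for the newline
    if len(current) > 1:
        chunks.append("\n".join(current))
    return chunks


print(chunk_csv("a,b\n1,2\n3,4\n5,6", max_chars=11))
# ['a,b\n1,2\n3,4', 'a,b\n5,6']
```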

## Resources

### Documentation

- 📖 [Claude API Documentation](https://docs.anthropic.com/en/api/messages)
- 🔧 [Skills Documentation](https://docs.claude.com/en/docs/agents-and-tools/agent-skills/overview)

### Support Articles

- 📚 [Teach Claude your way of working using Skills](https://support.claude.com/en/articles/12580051-teach-claude-your-way-of-working-using-skills) - User guide for working with Skills
- 🛠️ [How to create a skill with Claude through conversation](https://support.claude.com/en/articles/12599426-how-to-create-a-skill-with-claude-through-conversation) - Interactive skill creation guide

### Community & Support

- 💬 [Claude Support](https://support.claude.com)
- 🐙 [GitHub Issues](https://github.com/anthropics/claude-cookbooks/issues)

## Contributing

We welcome contributions! Please see [CONTRIBUTING.md](../CONTRIBUTING.md) for guidelines.

## License

This cookbook is provided under the MIT License. See [LICENSE](../LICENSE) for details.

## Acknowledgments

Special thanks to the Anthropic team for developing the Skills feature and providing the SDK.

---

**Questions?** Check the [FAQ](docs/FAQ.md) or open an issue.

**Ready to start?** Open [Notebook 1](notebooks/01_skills_introduction.ipynb) and let's build something amazing! 🎉
